[![Docs](https://img.shields.io/badge/docs-testdino.com-2563eb)](https://docs.testdino.com)
[![MCP](https://img.shields.io/badge/MCP-remote-6366f1)](https://docs.testdino.com/mcp/remote)
[![Playwright](https://img.shields.io/badge/Playwright-ready-2EAD33?logo=playwright)](https://playwright.dev)
[![License: MIT](https://img.shields.io/badge/License-MIT-green)](LICENSE)

# TestDino Plugins

Official plugins and integrations for [TestDino](https://app.testdino.com). They connect Playwright, CI/CD, and AI coding agents to your test data through the TestDino MCP server, so you can inspect runs, debug flaky tests, and manage manual testing in natural language.

> **Who is this for?** Teams running Playwright (or other automated suites) who want to reach their CI results, flaky-test history, and manual test assets from AI agents such as Claude Code, Cursor, and Codex without leaving the editor.

## Quick Start

Add the hosted TestDino MCP server to your AI agent's MCP config:

```json
{
  "mcpServers": {
    "testdino": {
      "url": "https://mcp.testdino.com"
    }
  }
}
```
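
If your config already lists other servers, merge this entry in rather than overwriting the file. A minimal sketch, assuming your client stores its config as plain JSON with a top-level `mcpServers` key (the file location and format vary by client); `add_testdino` is a hypothetical helper, not part of the plugin:

```python
import json
from pathlib import Path


def add_testdino(config_path: Path) -> dict:
    """Hypothetical helper: add the TestDino entry, keeping other servers."""
    # Assumption: the config is plain JSON; start empty if it does not exist yet.
    if config_path.exists():
        config = json.loads(config_path.read_text(encoding="utf-8"))
    else:
        config = {}

    # Reuse the existing server map so other entries are left untouched.
    servers = config.setdefault("mcpServers", {})
    servers["testdino"] = {"url": "https://mcp.testdino.com"}

    # Create missing parent directories, then write the merged config back.
    config_path.parent.mkdir(parents=True, exist_ok=True)
    config_path.write_text(json.dumps(config, indent=2) + "\n", encoding="utf-8")
    return config
```

Call it with your client's config path, for example `add_testdino(Path("mcp.json"))` (the filename here is a placeholder).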

Reload the client, start a **new chat**, then verify access:

```text
Use the TestDino connector. Call health and tell me which projects I have access to.
```

You should get back your identity, connector scope, and the `projectId` values you can use in follow-up prompts.
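
Behind that prompt, the client invokes the tool with an MCP `tools/call` request (JSON-RPC 2.0). A minimal sketch of the message; `tool_call` is a hypothetical helper, and your client builds, authenticates, and sends the real request for you:

```python
import json


def tool_call(request_id: int, name: str, arguments: dict) -> str:
    """Hypothetical helper: serialize an MCP tools/call request."""
    message = {
        "jsonrpc": "2.0",
        "id": request_id,  # echoed in the response so it can be matched
        "method": "tools/call",
        "params": {"name": name, "arguments": arguments},
    }
    return json.dumps(message)
```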

## Install in Claude Code

TestDino is packaged as a Claude Code plugin. Add the marketplace and install it:

```text
/plugin marketplace add testdino-hq/TestDino-Plugins
/plugin install testdino@testdino-plugins
```

This loads the TestDino skills and the remote MCP server. Start a **new chat**, sign in when prompted, and the TestDino tools become available.

## Plugins & Integrations

| Integration  | Description                                  | Repository                                                              | Status |
| ------------ | -------------------------------------------- | ----------------------------------------------------------------------- | ------ |
| testdino-mcp | Remote MCP server for AI coding agents       | [testdino-hq/testdino-mcp](https://github.com/testdino-hq/testdino-mcp) | Stable |

## What You Can Do

- **Connection & access** — validate access, discover organizations and projects
- **Test run analysis** — list runs and review failures by branch, commit, author, environment, and time range
- **Test case debugging** — inspect details, historical failures, retries, and artifacts
- **Manual testing** — create and update manual test cases, suites, and runs (including per-case results)
- **Releases** — list, inspect, create, and update releases or milestones
- **Exploratory sessions** — create and track exploratory testing sessions
- **Audits** — run the TestDino audit flow on Playwright test code

## Supported Integrations

- Playwright
- GitHub Actions and other CI/CD pipelines
- MCP-compatible AI agents (Claude Code, Cursor, Codex)

## Compatibility

| Component        | Requirement                                     |
| ---------------- | ----------------------------------------------- |
| AI agent         | Any MCP-compatible client                       |
| TestDino account | Access to a workspace with at least one project |
| Transport        | Remote MCP over HTTPS (`mcp.testdino.com`)      |
| Authentication   | OAuth 2.1 (sign in with your TestDino account)  |
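
OAuth 2.1 protects the authorization code flow with PKCE, which MCP clients normally handle during sign-in. If you are writing your own client, this is a minimal sketch of the PKCE values, assuming the server accepts the standard `S256` method from RFC 7636; the function names are hypothetical:

```python
import base64
import hashlib
import secrets


def make_code_verifier() -> str:
    """Hypothetical helper: 32 random bytes as 43 URL-safe characters."""
    return secrets.token_urlsafe(32)


def s256_challenge(verifier: str) -> str:
    """Hypothetical helper: unpadded base64url of SHA-256(verifier)."""
    # Assumption: the server supports code_challenge_method=S256.
    digest = hashlib.sha256(verifier.encode("ascii")).digest()
    return base64.urlsafe_b64encode(digest).rstrip(b"=").decode("ascii")


verifier = make_code_verifier()       # kept secret until the token request
challenge = s256_challenge(verifier)  # sent with the authorization request
```

The challenge goes out first and the verifier only at token exchange, so an intercepted authorization code cannot be redeemed on its own.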

## Usage Examples

Each line is a separate prompt you can send to your agent:

```text
Show test runs from the last hour
List failed test cases from the latest run
Find flaky tests in TestDino from the last 3 days
Debug the failing test case "visual.spec.js" in TestDino
Create a manual test case in TestDino for checkout
List releases in TestDino for project xyz
Mark TC-156 as passed in RUN-12
Assign TC-156 in RUN-12 to alice@example.com
Run a TestDino audit on this Playwright spec
```

## Ecosystem

- **Product** — [app.testdino.com](https://app.testdino.com)
- **Docs** — [docs.testdino.com](https://docs.testdino.com)
- **Remote MCP guide** — [docs.testdino.com/mcp/remote](https://docs.testdino.com/mcp/remote)
- **MCP server source** — [github.com/testdino-hq/testdino-mcp](https://github.com/testdino-hq/testdino-mcp)

## Troubleshooting

- **Authorization fails:** sign in with the TestDino account that has access to your workspace.
- **Server connects but no tools appear:** start a new chat; some clients attach MCP tools only at chat creation.
- **Project access missing:** reconnect with a token whose scope covers the project, then call `health` to confirm its `projectId` is listed.
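
If none of these apply, it can help to rule out a typo in the config itself. A minimal sketch that compares config text against the Quick Start entry, assuming the same JSON layout; `check_config` is a hypothetical helper and does not contact the server:

```python
import json

EXPECTED_URL = "https://mcp.testdino.com"


def check_config(text: str) -> list:
    """Hypothetical helper: return a list of problems (empty if none found)."""
    try:
        config = json.loads(text)
    except json.JSONDecodeError as err:
        return [f"invalid JSON: {err}"]

    # Assumption: servers live in an object under a top-level "mcpServers" key.
    servers = config.get("mcpServers") if isinstance(config, dict) else None
    if not isinstance(servers, dict):
        return ['missing "mcpServers" object']

    entry = servers.get("testdino")
    if not isinstance(entry, dict):
        return ['missing "testdino" entry']

    # Compare URLs while ignoring a trailing slash.
    url = str(entry.get("url", ""))
    if url.rstrip("/") != EXPECTED_URL:
        return [f"unexpected url: {url!r}"]
    return []
```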

## Contributing

1. Open an issue describing the change or bug.
2. Fork, branch, and submit a pull request against `main`.
3. Link related TestDino ecosystem repos in the PR description.

## Support

- Email — [support@testdino.com](mailto:support@testdino.com)
- Docs — [docs.testdino.com](https://docs.testdino.com)
